Chapter 01

Foreword

Over the past several months, AI agents have moved from experimental technology to production infrastructure in the enterprise. Unlike traditional software, which waits for human input, agents reason through problems, make decisions, and act autonomously, handling everything from multi-step coding workflows to cross-functional business processes.

This shift toward automated workflows and multi-step agentic systems fundamentally changes what organizations require from AI: models that are secure when handling proprietary data, compliant with industry regulations, and robust against adversarial attacks like jailbreaks.

In partnership with research firm Material, we surveyed over 500 technical leaders in the United States across company sizes and industries to understand how organizations are using agents today and where they see opportunity in 2026. What emerged is a clear picture of technology in transition: from task automation to strategic impact, from single-function pilots to cross-functional deployment, and from incremental efficiency to fundamental shifts in how work gets done.

The data shows this shift in concrete terms. More than half of organizations (57%) now deploy agents for multi-stage workflows, including 16% that have progressed to cross-functional processes spanning multiple teams. In 2026, 81% plan to tackle more complex use cases, with 39% developing agents for multi-step processes and 29% deploying them for cross-functional projects.
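A rough sketch of how these figures fit together, where every percentage is a share of respondents and the 39% and 29% groups do not overlap:

$$
\begin{aligned}
% The 16% is a subset of the 57%, measured on the same base
\text{multi-stage outside the cross-functional group today} &\approx 57\% - 16\% = 41\% \\
% The 39% and 29% groups are mutually exclusive
\text{other complex use cases planned for 2026} &\approx 81\% - (39\% + 29\%) = 13\%
\end{aligned}
$$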

Given the growth of agentic coding over the past 12 months, it's unsurprising that nearly 90% of organizations surveyed use AI to assist with coding today.

Organizations report that AI agents free up time across the entire development lifecycle, from planning and ideation (58%) to code generation, documentation, testing, and review (59% each).

The impact also extends well beyond software development. Outside engineering, the highest-impact use cases include data analysis and report generation (60%) and internal process automation (48%), and 56% of organizations plan to implement agents for research and reporting over the next year. And 80% report that these investments are already delivering measurable economic returns: actual ROI, not projected value or pilot results.

Beyond the eight in 10 organizations that believe AI agents have already delivered measurable ROI, another one in 10 expect agents to deliver more economic impact in the future. The question facing leaders in 2026 isn't whether to adopt AI agents but how to scale them strategically while addressing integration challenges (46%), data quality requirements (42%), and change management needs (39%).

Read on to learn more about how today's leaders are building AI agents in the enterprise.

Survey methodology

In partnership with Material, Anthropic surveyed over 500 technical leaders across company sizes and industries in late 2025 to understand current AI agent adoption patterns and future plans. Respondents included engineering leaders, IT executives, and technical decision-makers from organizations ranging from startups to large enterprises across multiple sectors.