Outlooks and perspectives
Chapter 06
Leading services providers expect 2026 to mark AI agents' transition from pilots to production systems. Anthropic's 2025 Economic Index, which analyzed over 3.5 million Claude conversations, shows that this shift is already underway and reveals where agentic adoption succeeds and where it stalls.
Accenture: Conversational interfaces will define enterprise AI
In 2026, AI agents will become essential enterprise tools, handling complex workflows and team collaboration at scale. The key enabler: conversational interfaces that let users interact with AI through natural dialogue rather than rigid commands.
Standalone language models struggle with complex tasks because they lack external context and can't take action independently. Pairing them with conversational interfaces unlocks capabilities like coding through dialogue.
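A minimal sketch of that pairing follows: a dialogue loop keeps the conversation history, lets the model request a tool, and feeds the result back as context. The names `stub_model`, `lookup_order`, and `run_turn`, the message format, and the order data are all hypothetical, and the stub stands in for a real model call.

```python
from typing import Callable, Dict, List, Tuple

Message = Tuple[str, str]  # (role, content); assumed format, not a real API

ORDERS = {"A-100": "shipped"}  # hypothetical external data the model cannot see


def lookup_order(order_id: str) -> str:
    """Hypothetical tool that reads from the external data."""
    return ORDERS.get(order_id, "unknown")


TOOLS: Dict[str, Callable[[str], str]] = {"lookup_order": lookup_order}


def stub_model(history: List[Message]) -> Message:
    """Hypothetical stand-in for a model: request a tool, then answer."""
    role, content = history[-1]
    if role == "user":
        # Treat the last word of the request as the order ID.
        return ("tool_call", "lookup_order " + content.split()[-1])
    return ("assistant", f"Order status: {content}")


def run_turn(history: List[Message], user_text: str, max_steps: int = 5) -> str:
    """Run one user turn, executing tool calls until the model answers."""
    history.append(("user", user_text))
    for _ in range(max_steps):
        role, content = stub_model(history)
        history.append((role, content))
        if role == "assistant":
            return content
        name, arg = content.split(" ", 1)
        history.append(("tool", TOOLS[name](arg)))  # result becomes context
    raise RuntimeError("step limit reached")


history: List[Message] = []
print(run_turn(history, "Where is order A-100"))  # Order status: shipped
```

The history list supplies the context and the tool table supplies the ability to act, which are the two things a standalone model lacks.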
The technical challenge is resilience. Traditional stateless systems are optimized for scalability but lose context when disrupted. AI interactions need to tolerate interruptions—network glitches, user breaks, system restarts—while maintaining continuity, similar to how human conversations naturally resume after disruption.
Accenture's Center for Advanced AI is building infrastructure on the Model Context Protocol (MCP) to enable stateful, resilient AI communication, with features like resumability, redelivery, and direct LLM sampling. The goal: agents that work seamlessly across platforms while preserving progress and context.
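One way to picture resumability and redelivery is a server-side log of numbered events plus a client that remembers the last ID it saw. The sketch below assumes an in-memory log and sequential integer IDs; `EventLog` and `Client` are hypothetical names, not Accenture's implementation or an MCP SDK interface.

```python
from typing import List, Tuple


class EventLog:
    """Hypothetical server-side log; assumes sequential IDs starting at 1."""

    def __init__(self) -> None:
        self._events: List[Tuple[int, str]] = []

    def append(self, payload: str) -> int:
        event_id = len(self._events) + 1
        self._events.append((event_id, payload))
        return event_id

    def replay_after(self, last_id: int) -> List[Tuple[int, str]]:
        # Event N sits at index N - 1, so this slice starts at event last_id + 1.
        return self._events[last_id:]


class Client:
    """Hypothetical client that tracks its position in the stream."""

    def __init__(self) -> None:
        self.last_id = 0
        self.received: List[str] = []

    def receive(self, event_id: int, payload: str) -> None:
        if event_id <= self.last_id:
            return  # ignore an event that was already processed
        self.received.append(payload)
        self.last_id = event_id

    def resume(self, log: EventLog) -> None:
        # Ask only for events newer than the last one seen.
        for event_id, payload in log.replay_after(self.last_id):
            self.receive(event_id, payload)


log, client = EventLog(), Client()
log.append("plan")
client.resume(log)
log.append("edit")  # emitted while the client is disconnected
log.append("test")
client.resume(log)  # reconnect and catch up
print(client.received)  # ['plan', 'edit', 'test']
```

Surviving a full system restart would also require writing the log and the client's last ID to durable storage, which this sketch omits.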
“2026 will separate enterprises that deployed AI agents from those that transformed around them. The ROI ceiling isn't set by the technology—it's set by the willingness to redistribute authority, redesign workflows, and trust intelligent systems with consequential decisions. Companies treating this as a technology implementation challenge will see incremental gains. Those recognizing it as a reinvention imperative will create compounding advantages that become impossible to replicate.”
Boston Consulting Group (BCG): 2026 will be the year agents drive real business impact
With low-value experimentation behind us, 2026 will mark the shift to agents driving measurable business results beyond coding. Early successes have come from constrained agents: systems designed for specific, bounded tasks. Autonomous agents promise more scalability and flexibility and, if built well, could change how companies operate.
Getting there requires several changes at once. Workers at all levels will need to reskill to collaborate with agents. Quality controls and managerial systems will need to evolve to handle non-human work product. More agent-ready infrastructure, such as remote MCP servers, will emerge and make broader ecosystems accessible to agents. The first reliable agent-to-agent workflows will appear in consumer contexts before reaching the enterprise. This increased connectivity will require companies to streamline and integrate their data, design their own agent ecosystems, and implement change programs spanning people, technology, and AI.
“If 2025 was the 'year of agents', 2026 will be the year we start to put them to work. The underlying AI models are racing ahead, but in the enterprise—legacy technology and processes lag behind. We find clients succeed and realize P&L impact faster when they focus on transforming their systems end-to-end with agents at the center, rather than as a tack-on to legacy processes. AI transformation must serve a business strategy, with the business challenges to solve as a North Star.”
Deloitte: Workforce transformation will determine who wins
Organizations will pivot from exploring agentic AI to scaling it in 2026 by redesigning workflows and entire business units. The hybrid human-machine workforce is coming into focus, but technical deployment is only half the challenge. The deeper risk is failing to sustain behavior change after workflows are transformed.
For enterprise AI programs to succeed, employees need to adopt new processes without regressing to old behaviors. This requires clear communication about how working with agents improves outcomes and enhances their workplace experience. It goes beyond training people to use new tools—organizations need to upskill their workforce and incentivize participation in transformed ways of working. Agent deployment and human behavior change need to happen in tandem.
“Even as organizations begin to unify their IT estate to capitalize on the capabilities agentic AI enables, they will also need to unify their workforce behind the transformation of work, generating buy-in and enthusiasm rather than skepticism and reluctance.”
Perspectives from Anthropic's 2025 Economic Index
Anthropic's 2025 Economic Index analyzed over 3.5 million anonymized Claude conversations to understand how AI is being used across industries. The findings reveal a clear pattern: enterprises are moving beyond experimentation toward systematic deployment, with usage concentrated in areas where AI capabilities are strongest and organizational barriers are lowest.
Enterprises are delegating, not collaborating
77% of business API usage shows automation patterns, meaning companies hand off complete tasks to AI rather than use it as a collaborative assistant. That share is significantly higher than in consumer usage, where it hovers around 50%. Enterprises are embedding AI into workflows as a workhorse, not necessarily as a thought partner. This aligns with our survey findings: 97% of respondents expect increased efficiency gains from their agentic deployments over the next 12 months.
Capability matters more than cost
The most expensive tasks have the highest usage rates. Businesses are deploying where model capabilities are strong and where automation creates real economic value. For technical decision makers, this suggests the ROI calculation should focus on business outcomes, not token costs. Complex code generation, multi-step research synthesis, and detailed document analysis all require more compute but deliver outsized returns when done well. Our survey with Material found similar sentiment: 96% of respondents felt optimistic about the business impact of AI agents at their company.
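A rough sketch of an outcome-based ROI comparison is below. The formula (expected value minus token and review costs), the field names, and every number are hypothetical assumptions chosen for illustration, not figures from the Economic Index or the survey.

```python
from dataclasses import dataclass


@dataclass(frozen=True)
class Task:
    """Hypothetical per-run economics, in dollars."""
    name: str
    token_cost: float     # model usage cost
    review_cost: float    # human time spent checking the output
    success_rate: float   # share of runs that produce a usable result
    value_if_done: float  # business value of one usable result


def expected_net_value(task: Task) -> float:
    """Assumed formula: expected value minus costs paid on every run."""
    return task.success_rate * task.value_if_done - task.token_cost - task.review_cost


# Illustrative inputs only.
tasks = [
    Task("tag a ticket", 0.01, 0.09, 0.9, 1.0),
    Task("refactor a module", 4.0, 20.0, 0.7, 150.0),
]

for task in sorted(tasks, key=expected_net_value, reverse=True):
    print(f"{task.name}: {expected_net_value(task):.2f}")
# refactor a module: 81.00
# tag a ticket: 0.80
```

With these inputs, ranking by token cost alone would favor the ticket task, while ranking by expected net value favors the task whose tokens cost 400 times more.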
Context is the real bottleneck
Complex tasks require disproportionately more context to execute well. There's a stable relationship across tasks: every 1% increase in input context length is associated with a 0.38% increase in output quality and length. For some organizations, costly data modernization and investments to surface contextual information may be the primary bottleneck for AI adoption. Companies with fragmented or siloed data will struggle to unlock sophisticated AI use cases.
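To see why the context requirement is disproportionate, the 0.38 figure can be read as an elasticity. The sketch below assumes that elasticity stays constant over large changes, which is an extrapolation; the symbols $x$ (input length), $y$ (output length), and $c$ (a constant) are introduced here for illustration.

$$
\ln y = c + 0.38 \ln x
\quad\Longrightarrow\quad
\frac{y_2}{y_1} = \left(\frac{x_2}{x_1}\right)^{0.38}
$$

$$
\frac{x_2}{x_1} = 2 \;\Rightarrow\; \frac{y_2}{y_1} = 2^{0.38} \approx 1.30,
\qquad
\frac{y_2}{y_1} = 2 \;\Rightarrow\; \frac{x_2}{x_1} = 2^{1/0.38} \approx 6.2
$$

Under that assumption, twice the input goes with roughly 30% more output, and twice the output goes with roughly six times the input. The figure describes an association across tasks, so it does not imply that padding a prompt will improve a given result.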
Usage is concentrated in predictable places
Nearly half of Claude's API traffic (44%) maps to computer and mathematical tasks. AI deployment succeeds where model capabilities are strong, deployment barriers are low, and employee adoption is quick. Tasks that require regulatory approval, dispersed tacit knowledge, or capabilities AI lacks see minimal adoption. Our survey reflects this pattern: nearly all organizations are adopting coding agents, followed by agents for similarly quantitative tasks such as supply chain optimization and financial planning.
The shift from augmentation to automation is accelerating
Over eight months, directive conversations, in which users delegate complete tasks, jumped from 27% to 39% of usage. Directive conversations are one form of automation, and their rise marks the first time automation usage as a whole has exceeded augmentation. Whether this shift is driven by improving model capabilities or by users learning to trust delegation, the direction is clear: enterprises are moving toward full task handoff. Our survey found the same: more than half of businesses already use AI agents to handle complex, multi-step workflows like customer service resolution and employee onboarding. These workflows often involve sensitive customer data, proprietary business logic, and access to internal systems, making trusted, secure AI technology essential for production deployment.
Geographic maturity predicts usage diversity
High-adoption regions show diverse AI applications across education, science, and business operations, while lower-adoption countries concentrate over 50% of usage on coding alone. Organizations tend to follow a similar path, diversifying beyond their initial use cases as their AI adoption matures, and that expansion is worth planning for.
The strategic takeaway
The biggest barrier to enterprise AI value isn't model capability or cost. It's organizational readiness, especially around data accessibility and context aggregation. Companies that invest in making their internal knowledge accessible to AI systems will be better positioned to capture value from increasingly capable models.
Additional resources
Setting your AI strategy for 2026? Check out other resources from our team:
Guides
- The Enterprise AI Transformation Guide: Learn how to accelerate the deployment and adoption of AI at your organization.
- Scaling Agentic Coding Across Your Organization: Get best practices and guidance from our Applied AI and engineering teams on how to drive agentic coding adoption at your company.
- Building Effective AI Agents: Architecture Patterns and Implementation Frameworks: Learn how technical teams at Anthropic and other organizations are building agentic workflows, single-agent systems, and multi-agent solutions to power enterprise use cases. Includes real-world agentic architectures you can deploy today.
Blog articles
- Building AI agents for startups: Learn how leading startups like eSentire and Gradient Labs build and deploy AI to accelerate the software development lifecycle, scale operations with lean teams, and even prototype new products.
- Building AI agents in healthcare and life sciences: Learn how leading healthcare and life sciences organizations like Novo Nordisk and Pfizer build AI agents that expedite drug discovery and clinical trials, streamline operations, and ensure regulatory compliance at scale.
- Building AI agents for financial services: Learn how leading financial services institutions like NBIM and Intuit TurboTax build AI agents that combat fraud, improve customer experiences, and generate real-time market analysis.
Start building with Claude
Contact our Sales team to build agents that handle complex workflows on the Claude Developer Platform or integrate Claude directly into your development environment with Claude Code.