The current landscape
Chapter 02
How organizations are deploying AI agents today.
More than half of businesses are deploying AI agents with multi-step workflows
Trend summary
Organizations are deploying AI agents for work that goes well beyond chat interfaces and single-step automation. More than half (57%) now use agents to handle multi-step workflows. That figure includes the 16% of organizations that have progressed to cross-functional or end-to-end processes spanning multiple teams or business functions.
| Response | Startups & SMBs | Mid-Market | Enterprises | Total |
|---|---|---|---|---|
| Agents that perform single-step tasks | 5% | 11% | 9% | 10% |
| Agents that perform multi-step workflows within a single department | 32% | 28% | 28% | 29% |
| Agents that perform multi-step workflows across functions or end-to-end processes | 13% | 15% | 20% | 16% |
| Agents that perform multi-step workflows and operate autonomously on complex tasks with limited human oversight | 8% | 12% | 15% | 12% |
| Agents that perform multi-step workflows (aggregate of the three multi-step categories above) | 53% | 55% | 62% | 57% |
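
The aggregate row can be checked against its components. The minimal sketch below assumes the three multi-step categories are mutually exclusive, that the single-step row is excluded, and that every published figure was rounded to the nearest whole percent. The percentages come from the table; the function and variable names are hypothetical.

```python
# Columns: Startups & SMBs, Mid-Market, Enterprises, Total (values from the table).
MULTI_STEP_ROWS = [
    (32, 28, 28, 29),  # within a single department
    (13, 15, 20, 16),  # across functions or end-to-end
    (8, 12, 15, 12),   # autonomous, limited human oversight
]
REPORTED_AGGREGATE = (53, 55, 62, 57)


def column_sums(rows):
    """Add the rows column by column (assumes mutually exclusive categories)."""
    return tuple(sum(column) for column in zip(*rows))


def within_rounding(summed, reported, n_addends):
    """Assumption: each addend and the reported figure may be off by 0.5 points."""
    return abs(summed - reported) <= 0.5 * (n_addends + 1)


sums = column_sums(MULTI_STEP_ROWS)
consistent = [
    within_rounding(s, r, len(MULTI_STEP_ROWS))
    for s, r in zip(sums, REPORTED_AGGREGATE)
]
print(sums)        # (53, 55, 63, 57)
print(consistent)  # [True, True, True, True]
```

Three columns match exactly. The enterprise column sums to 63% against a reported 62%, a gap small enough to be explained by rounding.
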
Why this matters
The shift from task automation to process orchestration represents a fundamentally different use case and a different value proposition. Organizations that master multi-step and cross-functional agent deployments can gain advantages in speed, consistency, and scale that single-step automation can't deliver. This is where AI moves from incremental efficiency gains to enabling new ways of working.
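
One way to picture the difference between a single task and an orchestrated process is a minimal sketch in which each step passes its output to the next. Everything here is a hypothetical illustration: the `Step` type, the purchase example, the departments, and the 500 budget limit are assumptions, and plain functions stand in for agent calls.

```python
from dataclasses import dataclass
from typing import Callable


@dataclass(frozen=True)
class Step:
    """Hypothetical unit of agent work owned by one department."""
    name: str
    department: str
    run: Callable[[dict], dict]


def run_workflow(steps: list[Step], state: dict) -> dict:
    """Run steps in order, feeding each step's output into the next."""
    for step in steps:
        state = step.run(state)
    return state


def scope(steps: list[Step]) -> str:
    """Label a workflow by step count and number of departments involved."""
    if len(steps) == 1:
        return "single-step"
    if len({step.department for step in steps}) == 1:
        return "multi-step, single department"
    return "multi-step, cross-functional"


# Hypothetical purchase process; the lambdas stand in for agent calls.
extract = Step("extract", "finance",
               lambda s: {**s, "amount": float(s["raw"].split(":")[1])})
check = Step("check_budget", "finance",
             lambda s: {**s, "approved": s["amount"] <= 500})  # assumed limit
order = Step("place_order", "procurement",
             lambda s: {**s, "ordered": s["approved"]})

result = run_workflow([extract, check, order], {"raw": "total:420"})
print(scope([extract]))                # single-step
print(scope([extract, check, order]))  # multi-step, cross-functional
print(result["ordered"])               # True
```

In this framing, the added value of orchestration lies in the handoffs: state moves from finance to procurement without a person re-entering it.
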
Nearly all organizations are adopting coding agents
Trend summary
More than 9 in 10 organizations now use AI to assist with coding. The vast majority (86%) have moved beyond experimentation and are deploying AI coding agents for production code, with enterprises leading adoption at 91% compared to 83% for small and mid-sized businesses. And 42% of organizations trust these agents to lead development work with human oversight, signaling a meaningful shift in how engineering teams are structured and how code gets written.
| How coding agents are used | Startups & SMBs | Mid-Market | Enterprises | Total |
|---|---|---|---|---|
| To write small code snippets and get code suggestions | 28% | 34% | 32% | 32% |
| To write boilerplate code and suggest code snippets | 27% | 37% | 34% | 35% |
| To build complete features with limited human review | 32% | 44% | 39% | 40% |
| To guide critical architecture decisions | 27% | 34% | 41% | 35% |
| To lead development, with humans in the loop to review code and set strategy | 39% | 39% | 47% | 42% |
| We don't use AI agents at my organization, coding or otherwise | 27% | 15% | 9% | 14% |
| We use coding agents across the SDLC (aggregate of the five usage categories above) | 73% | 86% | 91% | 86% |
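
The five usage rows add up to well over 100%, which suggests respondents could select several options, so the aggregate cannot be a simple sum. The minimal sketch below compares the aggregate with the complement of the "don't use" row. The percentages come from this section; the names are hypothetical.

```python
# Columns: Startups & SMBs, Mid-Market, Enterprises, Total (values from the table).
USAGE_ROWS = [
    (28, 34, 32, 32),  # small snippets and suggestions
    (27, 37, 34, 35),  # boilerplate
    (32, 44, 39, 40),  # complete features
    (27, 34, 41, 35),  # architecture decisions
    (39, 39, 47, 42),  # lead development
]
NON_USERS = (27, 15, 9, 14)
REPORTED_AGGREGATE = (73, 86, 91, 86)

# Column sums above 100 indicate overlapping (multi-select) answers.
usage_sums = tuple(sum(column) for column in zip(*USAGE_ROWS))

# 100 minus the "don't use" share, to compare with the reported aggregate.
complement = tuple(100 - share for share in NON_USERS)

print(usage_sums)                # (153, 188, 193, 184)
print(complement)                # (73, 85, 91, 86)
```

The complement matches the reported aggregate within one point in every column.
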
Why this matters
AI coding agents have moved from experimental to mainstream, with the majority of organizations already using them for production code. Organizations that adopt these tools strategically are accelerating delivery timelines, making better use of engineering resources, and freeing developers to focus on higher-value architectural and problem-solving work. The split between organizations that trust agents to lead development (42%) and those that use them only to assist suggests significant upside for teams that invest early in building expertise and establishing best practices.
AI coding agents boost developer productivity
Trend summary
AI agents are increasing productivity across the entire development lifecycle, not just in code generation. Nearly identical shares of organizations report time gains in four key areas: code generation (59%), research and documentation (59%), code review and testing (59%), and planning and ideation (58%).
| Activity with reported time gains | Startups & SMBs | Mid-Market | Enterprises | Total |
|---|---|---|---|---|
| Bug fixing / debugging | 45% | 56% | 54% | 54% |
| Code generation | 40% | 63% | 62% | 59% |
| Planning and ideation | 45% | 59% | 61% | 58% |
| Reviewing and testing code | 44% | 61% | 61% | 59% |
| Code refactoring / modernization | 40% | 55% | 61% | 54% |
| Codebase navigation | 35% | 53% | 56% | 52% |
| Research and documentation | 49% | 62% | 57% | 59% |
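
How evenly the gains are distributed depends on the segment. As a minimal sketch, the spread can be measured as the gap between the most and least cited activity in each column. Using the range as the measure is an assumption made for simplicity; the values come from the table and the names are hypothetical.

```python
SEGMENTS = ("Startups & SMBs", "Mid-Market", "Enterprises", "Total")

# Percent of respondents per activity, in the same column order as SEGMENTS.
TIME_GAINS = {
    "Bug fixing / debugging": (45, 56, 54, 54),
    "Code generation": (40, 63, 62, 59),
    "Planning and ideation": (45, 59, 61, 58),
    "Reviewing and testing code": (44, 61, 61, 59),
    "Code refactoring / modernization": (40, 55, 61, 54),
    "Codebase navigation": (35, 53, 56, 52),
    "Research and documentation": (49, 62, 57, 59),
}

# Assumed evenness measure: max minus min per column, in percentage points.
spread = {
    segment: max(column) - min(column)
    for segment, column in zip(SEGMENTS, zip(*TIME_GAINS.values()))
}
print(spread)
# {'Startups & SMBs': 14, 'Mid-Market': 10, 'Enterprises': 8, 'Total': 7}
```

By this measure the overall results sit within 7 points of each other, while startups and SMBs show twice that spread.
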
Why this matters
The impact spans planning, coding, review, and maintenance, which gives teams room to improve engineering velocity and code quality at the same time. Organizations that integrate AI agents across the full development process can compound these gains, turning what might be a 10-15% improvement in coding speed into meaningful acceleration of entire project timelines. The nearly even distribution across activities also suggests teams find value wherever they apply these tools, so success depends less on picking the "right" use case and more on systematic adoption.
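
A rough Amdahl's-law style calculation shows why breadth of adoption matters. This is a sketch, not a survey result: it assumes phases run sequentially, that phase $i$ takes a fraction $f_i$ of the original timeline $T$, and that agents raise its speed by a factor of $1 + g_i$. The symbols and the 30% coding share are illustrative assumptions; the 15% gain is the top of the 10-15% range.

$$
\frac{T'}{T} = \sum_i \frac{f_i}{1 + g_i}, \qquad \sum_i f_i = 1
$$

$$
\text{Coding only } (f_{\text{code}} = 0.30,\ g_{\text{code}} = 0.15): \quad \frac{T'}{T} = 0.70 + \frac{0.30}{1.15} \approx 0.961
$$

$$
\text{All phases } (g_i = 0.15 \text{ for every } i): \quad \frac{T'}{T} = \frac{1}{1.15} \approx 0.870
$$

Under these assumptions, speeding up coding alone shortens the project by about 4%, while the same gain applied to every phase shortens it by about 13%.
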
Leaders favor hybrid approaches to agentic development over building from scratch
Trend summary
Most organizations (47%) take a hybrid approach to AI agents, combining off-the-shelf solutions with custom-built components. About one in five (21%) rely entirely on pre-built agents, while a similar share (20%) build their own using APIs, open-source models, or developer toolkits that require coding expertise.
| Response | Startups & SMBs | Mid-Market | Enterprises | Total |
|---|---|---|---|---|
| We both buy off-the-shelf solutions and build ones internally with APIs or developer toolkits | 33% | 47% | 54% | 47% |
| We primarily purchase off-the-shelf solutions | 21% | 21% | 20% | 21% |
| We build agents using APIs or developer toolkits | 25% | 20% | 18% | 20% |
Why this matters
The hybrid model's lead suggests that no single approach delivers everything organizations need. Off-the-shelf agents get teams running quickly but often lack the customization required for specific workflows or proprietary systems. Fully custom builds offer control and differentiation but require significant engineering investment. The largest group of organizations finds value in the middle, using pre-built agents where they work well and investing development resources only where customization creates a meaningful advantage.
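
One possible shape for a hybrid setup is a thin routing layer that defaults to a purchased agent and sends only selected task types to in-house builds. The minimal sketch below is illustrative: the `Agent` interface, the class names, and the `pricing` task type are hypothetical and do not correspond to any vendor's API.

```python
from typing import Protocol


class Agent(Protocol):
    """Hypothetical interface shared by bought and built agents."""

    def handle(self, task: str) -> str: ...


class PrebuiltAgent:
    """Stand-in for an adapter around an off-the-shelf product."""

    def handle(self, task: str) -> str:
        return f"prebuilt:{task}"


class PricingAgent:
    """Stand-in for a custom agent tied to a proprietary system."""

    def handle(self, task: str) -> str:
        return f"custom:{task}"


class Router:
    """Use a custom agent when one is registered; otherwise use the default."""

    def __init__(self, default: Agent) -> None:
        self._default = default
        self._custom: dict[str, Agent] = {}

    def register(self, task_type: str, agent: Agent) -> None:
        self._custom[task_type] = agent

    def dispatch(self, task_type: str, task: str) -> str:
        return self._custom.get(task_type, self._default).handle(task)


router = Router(default=PrebuiltAgent())
router.register("pricing", PricingAgent())  # hypothetical differentiating workflow

print(router.dispatch("summarize", "meeting notes"))  # prebuilt:meeting notes
print(router.dispatch("pricing", "renewal quote"))    # custom:renewal quote
```

Because both kinds of agent sit behind one interface, a team could move a workflow from bought to built (or back) by changing a registration rather than the calling code.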