Chapter 03

Going deeper

Expanding use cases and measuring ROI.

Agentic use cases are expanding beyond coding

Trend summary

Organizations expect AI agents to expand well beyond engineering and IT functions over the next 12 months. Research and reporting leads adoption plans at 56%, with the strongest interest among mid-market (57%) and enterprise (58%) organizations, followed by supply chain optimization (49%), product development (48%), and financial planning and analysis (47%). The breadth of planned use cases signals a shift toward treating AI agents as enterprise-wide infrastructure rather than department-specific tools.

Chart: What types of agents does your organization intend to build in the next 12 months? (% of respondents)
Response                         Startups & SMBs  Mid-Market  Enterprises  Total
Research and reporting           44%              57%         58%          56%
Supply chain optimization        48%              47%         53%          49%
Product development              43%              50%         46%          48%
Financial planning and analysis  43%              47%         51%          47%
Regulatory compliance            37%              40%         45%          41%
Recruitment                      36%              36%         44%          39%
Vendor procurement               31%              31%         29%          31%

Why this matters

Research and reporting work spans every function and level of an organization. That makes it a high-leverage starting point: teams build institutional comfort with AI agents before deploying them in more sensitive or complex workflows. Organizations that successfully implement agents for research and analysis can establish governance frameworks, build internal expertise, and demonstrate ROI, all of which accelerate adoption for higher-stakes use cases like financial planning or supply chain decisions. Because these early deployments are cross-functional, capabilities compound across the business, not just within isolated teams.

In addition to coding, data analysis and process automation are the enterprise's most impactful agentic use cases

Trend summary

Beyond coding, the highest-impact AI agent use cases are data analysis and report generation (60% say this is one of the most impactful tasks) and internal process automation (48%). Enterprises are particularly bullish on data analysis and report generation, with 65% citing it as a high-impact application.

Chart: Which of the following agentic tasks have been the most impactful for your organization? (% of respondents)
Response                                           Startups & SMBs  Mid-Market  Enterprises  Total
Data analysis and report generation                60%              56%         65%          60%
Internal process automation                        45%              46%         52%          48%
Managing and summarizing internal knowledge bases  43%              39%         43%          41%
Complex customer query resolution                  33%              34%         37%          35%
Competitor and market monitoring                   32%              30%         30%          30%
Personalized content creation                      32%              25%         23%          25%

Why this matters

Data analysis and reporting work touches every part of an organization: finance needs monthly reports, sales needs pipeline analysis, and operations needs supply chain visibility. The enterprise enthusiasm is telling, because larger organizations typically have more data, more complex reporting requirements, and more people spending time on analysis work that agents can accelerate or automate entirely. Internal process automation delivers a different kind of value, reducing friction in repetitive workflows that slow teams down but don't require deep expertise. Organizations should prioritize use cases where agents can either amplify expert judgment (data analysis) or eliminate low-value work (process automation), rather than simply digitizing existing manual processes.

Efficiency gains are the primary unlock from AI agents

Trend summary

Organizations expect AI agents to deliver efficiency gains over the next 12 months, with 44% anticipating increased efficiency or faster task completion. Enterprises also expect a benefit beyond speed: 40% anticipate measurable cost savings from their agent deployments, compared with 32% of respondents overall.

Chart: What measurable outcomes does your organization expect from AI agents over the next 12 months? (% of respondents)
Response                                                Startups & SMBs  Mid-Market  Enterprises  Total
Increased efficiency / faster task completion           41%              46%         42%          44%
Higher quality / accuracy of outputs                    33%              34%         43%          37%
Improved customer satisfaction / experience             40%              37%         29%          35%
Improved employee productivity or capacity              32%              31%         39%          34%
Cost savings / reduced operating expenses               31%              27%         40%          32%
Revenue growth or new revenue streams                   29%              29%         30%          29%
Faster time-to-market for products or services          23%              27%         28%          27%
Stronger compliance or risk management                  20%              27%         18%          23%
Creation of new products, services, or business models  16%              21%         17%          19%

Why this matters

The split between efficiency gains and cost savings reveals two distinct paths for AI agents today, and both create room for what comes next. Speed improvements help organizations do more with existing resources, while cost savings, which enterprises are particularly well positioned to capture at scale, come from reducing manual effort and avoiding expensive errors. As organizations mature their agent deployments, these gains unlock categories of work that weren't economically viable before, such as comprehensive competitive analysis, continuous documentation, and proactive customer outreach. The organizations capturing the most value in 2026 will be pursuing opportunities that exist only because of compounding efficiency gains.
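
One way to see the split in the numbers is to compare the enterprise column with the total column of the expected-outcomes chart. The following is a minimal sketch, assuming a simple percentage-point difference is a fair way to read the gap. The percentages come from the chart; the names EXPECTED_OUTCOMES and enterprise_gaps are hypothetical, and this is not the survey's own methodology.

```python
# Percent of respondents expecting each outcome, copied from the chart.
# Hypothetical layout: outcome -> (enterprises, total).
EXPECTED_OUTCOMES = {
    "Increased efficiency / faster task completion": (42, 44),
    "Higher quality / accuracy of outputs": (43, 37),
    "Improved customer satisfaction / experience": (29, 35),
    "Improved employee productivity or capacity": (39, 34),
    "Cost savings / reduced operating expenses": (40, 32),
    "Revenue growth or new revenue streams": (30, 29),
    "Faster time-to-market for products or services": (28, 27),
    "Stronger compliance or risk management": (18, 23),
    "Creation of new products, services, or business models": (17, 19),
}


def enterprise_gaps(rows):
    """Hypothetical helper: enterprise share minus total share, largest first."""
    # Assumption: a raw percentage-point difference is the comparison of interest.
    gaps = {name: ent - total for name, (ent, total) in rows.items()}
    return sorted(gaps.items(), key=lambda item: item[1], reverse=True)


for name, gap in enterprise_gaps(EXPECTED_OUTCOMES):
    print(f"{gap:+d} pts  {name}")
```

On this reading, cost savings shows the widest enterprise gap (+8 points), while efficiency sits slightly below the total (-2 points). The total column includes enterprise respondents and the figures are rounded, so the gaps are best read as directional.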

Leaders expect AI agents to drive ROI across the company

Trend summary

In 2026, software development (57%) and customer service (55%) are expected to see the greatest near-term impact from AI agents, with marketing and sales (46%) and supply chain, logistics, and operations (44%) close behind.

Chart: In what functional areas do you expect AI agents to have the biggest impact at your organization over the next 12 months? (% of respondents)
Response                                 Startups & SMBs  Mid-Market  Enterprises  Total
Software development                     41%              60%         61%          57%
Customer service                         52%              56%         56%          55%
Marketing and sales                      49%              45%         47%          46%
Finance and accounting                   37%              45%         36%          41%
Supply chain, logistics, and operations  41%              44%         45%          44%
HR and recruiting                        40%              37%         43%          39%
Education and training                   31%              33%         42%          36%
Legal and compliance                     20%              18%         24%          20%

Why this matters

The four leading functions share characteristics that make them ideal proving grounds for AI agents: they involve high-volume repetitive work, require fast iteration cycles, and have clear performance metrics that make ROI measurable. Expected impact across these functions falls in a fairly narrow band, from 44% to 57%, which suggests multiple viable entry points rather than one dominant use case.

80% of leaders say AI agents are delivering financial value today

Trend summary

The majority of organizations (80%) report that their AI agent investments have already delivered measurable financial impact, and confidence is even higher looking forward: 88% expect measurable financial impact in the future. This isn't speculative ROI; most organizations say they are seeing concrete business value from their deployments.

Chart: To what extent do you agree or disagree with the following statements? Our investment in AI agents has already delivered measurable financial impact for our company (% of respondents)
Response  Startups & SMBs  Mid-Market  Enterprises  Total
Agree     72%              83%         79%          80%
Neutral   19%              11%         16%          14%
Disagree  9%               6%          5%           6%

Chart: To what extent do you agree or disagree with the following statements? Our investment in AI agents is expected to deliver measurable financial impact for our company in the future (% of respondents)
Response  Startups & SMBs  Mid-Market  Enterprises  Total
Agree     79%              87%         93%          88%
Neutral   17%              9%          7%           10%
Disagree  4%               3%          1%           3%

Why this matters

Organizations have moved past the proof-of-concept phase and into measurable returns, shifting the conversation from "should we invest?" to "how do we scale what's working?" These findings suggest that returns compound as organizations deploy agents across more use cases, refine their implementations, and build institutional knowledge. Early movers are building the expertise and infrastructure that will let them capture disproportionate value as the technology continues to mature.