Chapter 04

The path forward

Driving AI agent adoption in 2026.

Leaders are optimistic about the business impact of AI agents

Trend summary

Organizations across all segments expect AI agents to deliver meaningful business impact in 2026, with enterprises showing especially strong confidence in the technology's potential.

Chart: How optimistic are you about the role AI agents will play at your organization in 2026? Among decision makers who are director+ using only off-the-shelf AI agents (% of respondents)

| Response             | Startups & SMBs | Mid-Market | Enterprises | Total |
|----------------------|-----------------|------------|-------------|-------|
| Very optimistic      | 78%             | 38%        | 64%         | 54%   |
| Somewhat optimistic  | 22%             | 53%        | 36%         | 42%   |
| Neutral              | -               | 3%         | -           | 1%    |
| Somewhat pessimistic | -               | 3%         | -           | 1%    |
| Too early to say     | -               | 3%         | -           | 1%    |
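
One way to read this chart is to separate the breadth of optimism from its intensity. The minimal sketch below adds the two optimistic responses per segment (a "top-two-box" score, a common survey summary that the report itself does not name) using the chart's rounded percentages; the variable names are illustrative.

```python
# (very optimistic, somewhat optimistic) in percent, copied from the chart.
optimism = {
    "Startups & SMBs": (78, 22),
    "Mid-Market": (38, 53),
    "Enterprises": (64, 36),
    "Total": (54, 42),
}

# Assumption: a top-two-box score (very + somewhat) is a fair breadth measure.
top_two_box = {seg: very + some for seg, (very, some) in optimism.items()}

for seg, score in top_two_box.items():
    print(f"{seg}: {score}% optimistic, {optimism[seg][0]}% very optimistic")
```

Breadth varies little across segments (91% to 100%), while intensity ranges from 38% to 78%.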

Why this matters

Enterprise optimism is a significant signal because larger organizations typically move more cautiously: they have longer evaluation cycles, stricter governance requirements, and higher bars for proof of value. When enterprises express strong confidence, it suggests they're seeing results at scale, not just in pilots. Their confidence also tends to shape the broader market, since enterprise adoption drives vendor investment in security, compliance, and integration capabilities that eventually benefit organizations of all sizes.

Data quality and integration are the biggest barriers to AI agent adoption

Trend summary

Integration and data quality challenges top the list of implementation barriers across organizations of all sizes. Nearly half (46%) cite integration with existing systems as a primary obstacle, while 42% point to data access and quality issues and 43% to implementation costs. Small and mid-sized businesses face a distinct challenge: they're significantly more likely to struggle with the human side of adoption, including employee resistance and training needs (51% compared to lower rates among larger enterprises).

Chart: Which of the following challenges has your organization encountered so far/do they anticipate encountering with deploying AI agents? (% of respondents)
ResponseStartups & SMBsMid-MarketEnterprisesTotal
Integration with existing systems44%46%46%46%
Data access / data quality33%46%40%42%
Cost of implementation48%43%40%43%
Employee resistance or training needs51%38%36%39%
Security or compliance concerns36%40%44%40%
Lack of internal expertise / skills40%35%33%35%
Unclear ROI or business case17%19%21%20%
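
The totals hide how the leading barrier changes with company size. A minimal sketch, using the chart's rounded percentages, picks the most-cited barrier for each segment; the shortened labels and the `top_barriers` helper are illustrative, and it assumes equal rounded values should be treated as ties.

```python
SEGMENTS = ("Startups & SMBs", "Mid-Market", "Enterprises")

# Percent of respondents per segment, in SEGMENTS order (labels shortened).
barriers = {
    "Integration": (44, 46, 46),
    "Data access / quality": (33, 46, 40),
    "Cost": (48, 43, 40),
    "Resistance / training": (51, 38, 36),
    "Security / compliance": (36, 40, 44),
    "Lack of expertise": (40, 35, 33),
    "Unclear ROI": (17, 19, 21),
}


def top_barriers(index: int) -> list[str]:
    """Hypothetical helper: all barriers sharing a segment's highest value."""
    # Assumption: equal rounded percentages count as a tie.
    best = max(values[index] for values in barriers.values())
    return [name for name, values in barriers.items() if values[index] == best]


leaders = {seg: top_barriers(i) for i, seg in enumerate(SEGMENTS)}

for seg, names in leaders.items():
    print(f"{seg}: {', '.join(names)}")
```

On these figures, resistance and training lead for startups and SMBs, integration and data quality tie for the mid-market, and integration leads for enterprises.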

Why this matters

These barriers are predictable and addressable, but they require different strategies depending on your organization's size and maturity. Enterprises need to prioritize technical integration and data infrastructure work upfront, treating AI deployment as a systems challenge rather than just a software purchase. In every segment, organizations that address the technical and change management dimensions together are likely to see faster time-to-value than those focused on technology alone.

AI agents are shifting employee time away from rote tasks and toward strategic work

Trend summary

Agents are shifting how employees spend their time. More organizations report increased time on skill development (70%), strategic work (66%), and relationship building (60%) than on routine execution (56%).

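Chart: What tasks do your employees spend more time on since deploying AI agents? (% of respondents)

| Response                                        | Startups & SMBs | Mid-Market | Enterprises | Total |
|-------------------------------------------------|-----------------|------------|-------------|-------|
| Strategic / creative work                       | 57%             | 65%        | 70%         | 66%   |
| Relationship building with clients / colleagues | 52%             | 62%        | 58%         | 60%   |
| Learning new skills                             | 63%             | 71%        | 74%         | 70%   |
| Routine / repetitive tasks                      | 39%             | 60%        | 56%         | 56%   |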

Why this matters

This addresses one of the core questions about AI adoption: whether it primarily displaces work or elevates it. The data leans toward the latter, with agents handling more execution while humans focus on judgment, relationships, and learning, although a majority (56%) also report more time on routine tasks. That shift has implications beyond productivity metrics: teams that spend more time on strategy and skill-building become more valuable over time, not less. Organizations should design agent deployments with this goal in mind, measuring not just task completion rates but whether people are working on progressively higher-leverage problems. Companies that use agents to develop their people while improving efficiency will build sustainable advantages over those focused solely on cost reduction.
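
One simple way to measure that shift is to track the share of working hours spent on higher-leverage work before and after a deployment. The sketch below is an assumption rather than a metric from the survey: it borrows the chart's four categories, while the function name and the weekly hours are hypothetical.

```python
# Assumption: these three categories count as higher-leverage work.
HIGH_LEVERAGE = {"strategic", "relationship", "learning"}


def high_leverage_share(hours: dict[str, float]) -> float:
    """Hypothetical metric: fraction of logged hours in HIGH_LEVERAGE."""
    total = sum(hours.values())
    if total == 0:
        return 0.0  # Nothing logged, so avoid dividing by zero.
    return sum(h for cat, h in hours.items() if cat in HIGH_LEVERAGE) / total


# Hypothetical weekly hours for one employee, not survey data.
before = {"strategic": 8, "relationship": 6, "learning": 2, "routine": 24}
after = {"strategic": 12, "relationship": 8, "learning": 4, "routine": 16}

shift = high_leverage_share(after) - high_leverage_share(before)
print(f"{shift * 100:+.0f} points")  # +20 points
```

Using a share rather than raw hours keeps the metric comparable across people with different schedules, and it falls if routine work grows faster than strategic work.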

8 in 10 businesses plan to implement more complex agents in 2026

Trend summary

The majority of organizations (81%) plan to move beyond simple task automation toward more complex AI projects in 2026, with enterprises leading this shift at 87% compared to 78% of SMBs. Looking at what "more complex" actually means: 39% expect to develop agents that handle multi-step processes, while 29% plan to deploy agents for cross-functional projects that span multiple teams or departments.

Chart: Over the next year, which best describes your organization's plans for building AI agents? (% of respondents)

| Response                                                                                    | Startups & SMBs | Mid-Market | Enterprises | Total |
|---------------------------------------------------------------------------------------------|-----------------|------------|-------------|-------|
| Building agents for repetitive single-step tasks (e.g., data entry, basic customer queries) | 16%             | 20%        | 11%         | 16%   |
| Developing agents for multi-step processes within single departments                        | 43%             | 40%        | 35%         | 39%   |
| Deploying agents for cross-functional projects                                              | 23%             | 26%        | 38%         | 29%   |
| Creating autonomous agents for strategic initiatives requiring minimal human oversight      | 12%             | 12%        | 14%         | 13%   |
| We don't plan to build or implement AI agents                                               | 7%              | 2%         | 2%          | 3%    |
| Using AI agents for multi-step tasks (aggregate of the above categories)                    | 77%             | 78%        | 87%         | 81%   |
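
The chart does not spell out which rows feed the aggregate. A quick check, assuming it combines the multi-step, cross-functional, and autonomous rows (and that each figure was rounded independently), compares their sum with the reported value; the variable names are illustrative.

```python
# Assumption: aggregate = multi-step + cross-functional + autonomous rows.
# Each entry: ((multi-step, cross-functional, autonomous), reported aggregate).
plans = {
    "Startups & SMBs": ((43, 23, 12), 77),
    "Mid-Market": ((40, 26, 12), 78),
    "Enterprises": ((35, 38, 14), 87),
    "Total": ((39, 29, 13), 81),
}

# Difference, in points, between the summed rows and the reported aggregate.
gaps = {seg: sum(parts) - reported for seg, (parts, reported) in plans.items()}

# Four figures rounded to whole points can each be off by up to 0.5.
MAX_ROUNDING_GAP = 4 * 0.5
consistent = all(abs(gap) <= MAX_ROUNDING_GAP for gap in gaps.values())

print(gaps, consistent)
```

Three columns match exactly. For startups and SMBs the rows sum to 78% against a reported 77%, a one-point gap that rounding alone could explain.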

Why this matters

Organizations are preparing to tackle harder problems with AI: work that requires coordination across systems, functions, and decision points. Companies that identify their highest-leverage complex use cases now can build capabilities and institutional knowledge while others are still focused on basic automation. Think customer intelligence that informs sales strategy, contract lifecycle management that connects legal with procurement, or strategic planning agents that synthesize inputs from finance, operations, and product teams.